# Hookify Plugin

Create custom hooks that prevent unwanted behaviors, either from explicit instructions or by analyzing conversation patterns.

## Overview

The hookify plugin makes it simple to create hooks without editing complex `hooks.json` files. Instead, you create lightweight markdown configuration files that define patterns to watch for and messages to show when those patterns match.

**Key features:**
- 🎯 Analyze conversations to find unwanted behaviors automatically
- 📝 Simple markdown configuration files with YAML frontmatter
- 🔍 Regex pattern matching for powerful rules
- 🚀 No coding required - just describe the behavior
- 🔄 Easy enable/disable without restarting

## Quick Start

### 1. Create Your First Rule

```
/hookify Warn me when I use rm -rf commands
```

This analyzes your request and creates a rule file such as `.claude/hookify.warn-rm.local.md`.

### 2. Test It Immediately

**No restart needed!** Rules take effect on the very next tool use.

Ask Claude to run a command that should trigger the rule:
```
Run rm -rf /tmp/test
```

You should see the warning message immediately!

## Usage

### Main Command: /hookify

**With arguments:**
```
/hookify Don't use console.log in TypeScript files
```
Creates a rule from your explicit instructions.

**Without arguments:**
```
/hookify
```
Analyzes recent conversation to find behaviors you've corrected or been frustrated by.

### Helper Commands

**List all rules:**
```
/hookify:list
```

**Configure rules interactively:**
```
/hookify:configure
```
Enable/disable existing rules through an interactive interface.

**Get help:**
```
/hookify:help
```

## Rule Configuration Format

### Simple Rule (Single Pattern)

`.claude/hookify.dangerous-rm.local.md`:
```markdown
---
name: block-dangerous-rm
enabled: true
event: bash
pattern: rm\s+-rf
action: block
---

⚠️ **Dangerous rm command detected!**

This command could delete important files. Please:
- Verify the path is correct
- Consider using a safer approach
- Make sure you have backups
```

**Action field:**
- `warn`: Shows warning but allows operation (default)
- `block`: Prevents operation from executing (PreToolUse) or stops session (Stop events)
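
To make the file layout concrete, here is a minimal sketch of how a single-pattern rule splits into settings and a message. It assumes flat `key: value` frontmatter only (no `conditions` list). The `parse_simple_rule` helper and the `warn-rm` rule are hypothetical and are not the plugin's actual parser.

```python
def parse_simple_rule(text):
    """Hypothetical helper: split a simple rule file into (settings, message)."""
    lines = text.splitlines()
    # Assumption: line 0 is "---" and the next "---" line closes the frontmatter.
    end = lines.index("---", 1)
    settings = {}
    for line in lines[1:end]:
        # Split on the first colon only, so a pattern may itself contain colons.
        key, _, value = line.partition(":")
        settings[key.strip()] = value.strip()
    # An omitted action falls back to the documented default.
    settings.setdefault("action", "warn")
    message = "\n".join(lines[end + 1:]).strip()
    return settings, message


# Hypothetical rule with no action field.
RULE = r"""---
name: warn-rm
enabled: true
event: bash
pattern: rm\s+-rf
---

Dangerous rm command detected!
"""

settings, message = parse_simple_rule(RULE)
print(settings["action"])  # warn
print(message)             # Dangerous rm command detected!
```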

### Advanced Rule (Multiple Conditions)

`.claude/hookify.sensitive-files.local.md`:
```markdown
---
name: warn-sensitive-files
enabled: true
event: file
action: warn
conditions:
  - field: file_path
    operator: regex_match
    pattern: \.env$|credentials|secrets
  - field: new_text
    operator: contains
    pattern: KEY
---

🔐 **Sensitive file edit detected!**

Ensure credentials are not hardcoded and file is in .gitignore.
```

**All conditions must match** for the rule to trigger.
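
The AND behavior of `warn-sensitive-files` can be sketched as follows. This uses `re.search` for `regex_match` and a substring check for `contains`; the function name and sample inputs are hypothetical.

```python
import re


def sensitive_file_rule_fires(file_path, new_text):
    """Hypothetical model of the two conditions in warn-sensitive-files."""
    conditions = [
        # regex_match: the pattern must match the field.
        re.search(r"\.env$|credentials|secrets", file_path) is not None,
        # contains: a substring check.
        "KEY" in new_text,
    ]
    # The rule fires only when every condition holds.
    return all(conditions)


print(sensitive_file_rule_fires(".env", "API_KEY=abc"))        # True
print(sensitive_file_rule_fires(".env", "DEBUG=1"))            # False
print(sensitive_file_rule_fires("src/app.py", "API_KEY=abc"))  # False
```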

## Event Types

- **`bash`**: Triggers on Bash tool commands
- **`file`**: Triggers on Edit, Write, MultiEdit tools
- **`stop`**: Triggers when Claude wants to stop (for completion checks)
- **`prompt`**: Triggers on user prompt submission
- **`all`**: Triggers on all events
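
For tool calls, the list above amounts to a lookup from tool name to event type. The sketch below illustrates that mapping; `TOOL_EVENTS` and `rule_applies` are hypothetical names, and `stop` and `prompt` are left out because they are not triggered by a tool.

```python
# Hypothetical table built from the event list: tool name -> event type.
TOOL_EVENTS = {
    "Bash": "bash",
    "Edit": "file",
    "Write": "file",
    "MultiEdit": "file",
}


def rule_applies(rule_event, tool_name):
    """Hypothetical check: should a rule with this event run for this tool?"""
    # "all" matches every tool; other events must equal the tool's mapped event.
    return rule_event == "all" or TOOL_EVENTS.get(tool_name) == rule_event


print(rule_applies("file", "MultiEdit"))  # True
print(rule_applies("bash", "Write"))      # False
print(rule_applies("all", "Bash"))        # True
```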

## Pattern Syntax

Patterns use Python regex syntax (the `re` module):

| Pattern | Matches | Example |
|---------|---------|---------|
| `rm\s+-rf` | rm -rf | rm -rf /tmp |
| `console\.log\(` | console.log( | console.log("test") |
| `(eval\|exec)\(` | eval( or exec( | eval("code") |
| `\.env$` | files ending in .env | .env, .env.local |
| `chmod\s+777` | chmod 777 | chmod 777 file.txt |

**Tips:**
- Use `\s` for whitespace
- Escape special characters: `\.` for a literal dot
- Use `|` for OR: `(foo|bar)`
- Use `.*` to match any run of characters on a line
- Set `action: block` for dangerous operations
- Set `action: warn` (or omit) for informational warnings
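
You can try these patterns outside the plugin before putting them in a rule. This sketch tests them with `re.search`; the `matches` helper is an illustrative addition.

```python
import re


def matches(pattern, text):
    """Hypothetical helper: True if the pattern is found anywhere in the text."""
    return re.search(pattern, text) is not None


print(matches(r"rm\s+-rf", "rm -rf /tmp"))                # True
print(matches(r"console\.log\(", 'console.log("test")'))  # True
print(matches(r"(eval|exec)\(", 'eval("code")'))          # True
print(matches(r"chmod\s+777", "chmod 777 file.txt"))      # True

# "$" anchors at the end of the string.
print(matches(r"\.env$", ".env"))                         # True
```

The backslash before `|` in the table source is only Markdown escaping. In a rule file, write a bare `|`, because `\|` in a regex matches a literal pipe character.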

## Examples

### Example 1: Block Dangerous Commands

```markdown
---
name: block-destructive-ops
enabled: true
event: bash
pattern: rm\s+-rf|dd\s+if=|mkfs|format
action: block
---

🛑 **Destructive operation detected!**

This command can cause data loss. Operation blocked for safety.
Please verify the exact path and use a safer approach.
```

**This rule blocks the operation** - Claude will not be allowed to execute these commands.
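
Because a blocking rule stops every command it matches, it is worth checking for false positives first. The sketch below assumes `re.search` semantics and compares the rule's pattern with a hypothetical narrower variant that only matches `format` at the start of the command. The sample commands are illustrative.

```python
import re

# Pattern from block-destructive-ops.
BROAD = re.compile(r"rm\s+-rf|dd\s+if=|mkfs|format")
# Hypothetical variant: "format" counts only as the first word of the command.
NARROW = re.compile(r"rm\s+-rf|dd\s+if=|mkfs|^format\s")


def verdicts(command):
    """Return (broad pattern matches, narrow pattern matches)."""
    return bool(BROAD.search(command)), bool(NARROW.search(command))


print(verdicts("mkfs.ext4 /dev/sdb1"))       # (True, True)
print(verdicts("npm run format"))            # (True, False)
print(verdicts("git log --format=oneline"))  # (True, False)
print(verdicts("rm -fr build"))              # (False, False)
```

The last case shows the opposite gap: neither pattern catches `rm -fr`, so treat a regex rule as a guardrail rather than a guarantee.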

### Example 2: Warn About Debug Code

```markdown
---
name: warn-debug-code
enabled: true
event: file
pattern: console\.log\(|debugger;|print\(
action: warn
---

🐛 **Debug code detected**

Remember to remove debugging statements before committing.
```

**This rule warns but allows** - Claude sees the message but can still proceed.
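
To preview which lines of an edit would set off this warning, you can scan sample text with the same pattern. This is a sketch assuming `re.search` semantics; `flagged_lines`, the sample edit, and the `\bprint\(` variant are hypothetical.

```python
import re

# Pattern from warn-debug-code.
DEBUG = r"console\.log\(|debugger;|print\("
# Hypothetical variant: \b requires "print" to start a word.
DEBUG_WORD = r"console\.log\(|debugger;|\bprint\("


def flagged_lines(pattern, new_text):
    """Hypothetical helper: return the lines that contain a match."""
    return [line for line in new_text.splitlines() if re.search(pattern, line)]


EDIT = "digest = fingerprint(cert)\nprint(digest)"
print(flagged_lines(DEBUG, EDIT))       # ['digest = fingerprint(cert)', 'print(digest)']
print(flagged_lines(DEBUG_WORD, EDIT))  # ['print(digest)']
```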

### Example 3: Require Tests Before Stopping

```markdown
---
name: require-tests-run
enabled: false
event: stop
action: block
conditions:
  - field: transcript
    operator: not_contains
    pattern: npm test|pytest|cargo test
---

**Tests not detected in transcript!**

Before stopping, please run tests to verify your changes work correctly.
```

**This blocks Claude from stopping** if no test commands appear in the session transcript. Enable only when you want strict enforcement.
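
The intended logic is "block only when none of the test commands appear". A minimal sketch follows. The `should_block_stop` name and sample transcripts are hypothetical.

```python
TEST_COMMANDS = ["npm test", "pytest", "cargo test"]


def should_block_stop(transcript):
    """Hypothetical model: block when no test command appears in the transcript."""
    return all(command not in transcript for command in TEST_COMMANDS)


print(should_block_stop("edited app.py"))  # True
print(should_block_stop("ran pytest -q"))  # False
```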

## Advanced Usage

### Multiple Conditions

Check multiple fields simultaneously:

```markdown
---
name: api-key-in-typescript
enabled: true
event: file
conditions:
  - field: file_path
    operator: regex_match
    pattern: \.tsx?$
  - field: new_text
    operator: regex_match
    pattern: (API_KEY|SECRET|TOKEN)\s*=\s*["']
---

🔐 **Hardcoded credential in TypeScript!**

Use environment variables instead of hardcoded values.
```
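
The sketch below runs both conditions of this rule against a few sample edits to show what it does and does not catch. It assumes `regex_match` behaves like `re.search`; the function name and samples are hypothetical.

```python
import re

TS_FILE = re.compile(r"\.tsx?$")
CREDENTIAL = re.compile(r"""(API_KEY|SECRET|TOKEN)\s*=\s*["']""")


def credential_rule_fires(file_path, new_text):
    """Hypothetical model of api-key-in-typescript: both regexes must match."""
    return bool(TS_FILE.search(file_path)) and bool(CREDENTIAL.search(new_text))


# String literal assigned in a .ts file.
print(credential_rule_fires("src/api.ts", 'const API_KEY = "abc"'))  # True
# No quote follows "=", so reading from the environment passes.
print(credential_rule_fires("src/api.ts", "const API_KEY = process.env.API_KEY"))  # False
# The file extension does not match.
print(credential_rule_fires("src/api.js", 'const API_KEY = "abc"'))  # False
# A type annotation between the name and "=" hides the assignment.
print(credential_rule_fires("src/api.ts", 'const API_KEY: string = "abc"'))  # False
```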

### Operators Reference

- `regex_match`: Field must match the regex pattern (most common)
- `contains`: Field must contain the pattern
- `equals`: Field must equal the pattern exactly
- `not_contains`: Field must NOT contain the pattern
- `starts_with`: Field must start with the pattern
- `ends_with`: Field must end with the pattern
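
One way to read these operators is as plain string predicates. This is a minimal sketch in which only `regex_match` treats the pattern as a regex; `OPERATORS` and `check_condition` are hypothetical names, not the plugin's internals.

```python
import re

# regex_match applies a regex; the others are substring, exact, prefix and suffix checks.
OPERATORS = {
    "regex_match": lambda value, pattern: re.search(pattern, value) is not None,
    "contains": lambda value, pattern: pattern in value,
    "equals": lambda value, pattern: value == pattern,
    "not_contains": lambda value, pattern: pattern not in value,
    "starts_with": lambda value, pattern: value.startswith(pattern),
    "ends_with": lambda value, pattern: value.endswith(pattern),
}


def check_condition(operator, value, pattern):
    """Hypothetical helper: apply one operator to one field value."""
    return OPERATORS[operator](value, pattern)


print(check_condition("starts_with", "rm -rf /tmp", "rm"))       # True
print(check_condition("regex_match", "rm -rf /tmp", r"rm\s+-"))  # True
# The same regex text is not found as a literal substring.
print(check_condition("contains", "rm -rf /tmp", r"rm\s+-"))     # False
```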

### Field Reference

**For bash events:**
- `command`: The bash command string

**For file events:**
- `file_path`: Path to file being edited
- `new_text`: New content being added (Edit, Write)
- `old_text`: Old content being replaced (Edit only)
- `content`: File content (Write only)

**For prompt events:**
- `user_prompt`: The user's submitted prompt text

**For stop events:**
- Use general matching on session state
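
A condition needs a field that its event provides. The sketch below checks a rule's fields against this reference, taking `transcript` from Example 3; `EVENT_FIELDS` and `unknown_fields` are hypothetical names.

```python
# Fields documented for each event.
EVENT_FIELDS = {
    "bash": {"command"},
    "file": {"file_path", "new_text", "old_text", "content"},
    "prompt": {"user_prompt"},
    "stop": {"transcript"},
}


def unknown_fields(event, used_fields):
    """Hypothetical helper: list fields not documented for this event."""
    return sorted(set(used_fields) - EVENT_FIELDS[event])


print(unknown_fields("file", ["file_path", "new_text"]))  # []
print(unknown_fields("bash", ["file_path"]))              # ['file_path']
```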

## Management

### Enable/Disable Rules

**Temporarily disable:**
Edit the rule's `.local.md` file and set `enabled: false`.

**Re-enable:**
Set `enabled: true`.

**Or use the interactive tool:**
```
/hookify:configure
```
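
Since a rule is just a text file, the toggle can also be scripted. A minimal sketch, assuming the first line that starts with `enabled:` is the frontmatter setting; `set_enabled` is a hypothetical helper, and the demo writes to a temporary directory so no real rule is changed.

```python
import re
import tempfile
from pathlib import Path


def set_enabled(path, enabled):
    """Hypothetical helper: rewrite the first "enabled:" line of a rule file."""
    value = "true" if enabled else "false"
    text = path.read_text(encoding="utf-8")
    # Assumption: the first line starting with "enabled:" is in the frontmatter.
    updated = re.sub(r"^enabled:.*$", f"enabled: {value}", text,
                     count=1, flags=re.MULTILINE)
    path.write_text(updated, encoding="utf-8")


with tempfile.TemporaryDirectory() as tmp:
    rule = Path(tmp) / "hookify.my-rule.local.md"
    rule.write_text("---\nname: my-rule\nenabled: true\n---\n", encoding="utf-8")
    set_enabled(rule, False)
    result = rule.read_text(encoding="utf-8")

print("enabled: false" in result)  # True
```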

### Delete Rules

Delete the rule's `.local.md` file:
```bash
rm .claude/hookify.my-rule.local.md
```

### View All Rules

```
/hookify:list
```

## Installation

This plugin is part of the Claude Code Marketplace. It should be auto-discovered when the marketplace is installed.

**Manual testing:**
```bash
cc --plugin-dir /path/to/hookify
```

## Requirements

- Python 3.7+
- No external dependencies (uses stdlib only)

## Troubleshooting

**Rule not triggering:**
1. Check that the rule file exists in the `.claude/` directory (in the project root, not the plugin directory)
2. Verify `enabled: true` in the frontmatter
3. Test the regex pattern separately
4. Skip the restart: rules should take effect on the next tool use
5. Run `/hookify:list` to see whether the rule is loaded
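
The first three checks can be partly automated. This sketch assumes rule files follow the `hookify.*.local.md` naming used throughout this README and that patterns are unquoted; `check_rules` is a hypothetical helper. It only verifies that each pattern compiles, not that it matches what you intend.

```python
import re
from pathlib import Path


def check_rules(project_root):
    """Hypothetical helper: report common problems with rule files."""
    rules_dir = Path(project_root) / ".claude"
    if not rules_dir.is_dir():
        return ["no .claude/ directory in project root"]
    problems = []
    # Assumption: rule files are named hookify.<name>.local.md.
    for path in sorted(rules_dir.glob("hookify.*.local.md")):
        text = path.read_text(encoding="utf-8")
        if not re.search(r"^enabled:[ \t]*true[ \t]*$", text, re.MULTILINE):
            problems.append(f"{path.name}: not enabled")
        # Collects top-level patterns and indented ones under "conditions".
        for pattern in re.findall(r"^[ \t]*pattern:[ \t]*(.+)$", text, re.MULTILINE):
            try:
                re.compile(pattern)
            except re.error:
                problems.append(f"{path.name}: invalid regex {pattern}")
    return problems


for problem in check_rules("."):
    print(problem)
```

Run it from the project root. An "invalid regex" report may be harmless for operators such as `contains` or `equals`, if they treat the pattern as literal text.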

**Import errors:**
- Ensure Python 3 is available: `python3 --version`
- Check that the hookify plugin is installed

**Pattern not matching:**
- Test the regex: `python3 -c "import re; print(re.search(r'pattern', 'text'))"` (prints `None` when there is no match)
- Use unquoted patterns in YAML to avoid escaping issues
- Start simple, then add complexity

**Hook seems slow:**
- Keep patterns simple (avoid complex regex)
- Use specific event types (`bash`, `file`) instead of `all`
- Limit the number of active rules
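
One common source of slow regexes is a nested quantifier, which makes Python's backtracking engine try exponentially many splits when a match fails. The sketch below times two hypothetical patterns that match the same strings; exact timings depend on your machine.

```python
import re
import timeit

# Hypothetical patterns: both look for a run of "a" at the end of the text.
NESTED = re.compile(r"(a+)+$")  # nested quantifier, backtracks heavily on failure
FLAT = re.compile(r"a+$")       # single quantifier, fails quickly

# The trailing "!" makes both searches fail, which is the slow case for NESTED.
TEXT = "a" * 20 + "!"

for name, pattern in (("nested", NESTED), ("flat", FLAT)):
    seconds = timeit.timeit(lambda: pattern.search(TEXT), number=1)
    print(f"{name}: {seconds:.6f}s")
```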

## Contributing

Found a useful rule pattern? Consider sharing example files via PR!

## Future Enhancements

- Severity levels (error/warning/info distinctions)
- Rule templates library
- Interactive pattern builder
- Hook testing utilities
- JSON format support (in addition to markdown)

## License

MIT License
