---
description: Enable or disable hookify rules interactively
allowed-tools: ["Glob", "Read", "Edit", "AskUserQuestion", "Skill"]
---

# Configure Hookify Rules

**Load the `hookify:writing-rules` skill first** to understand the rule format.

Enable or disable existing hookify rules by letting the user pick them from an interactive prompt.

## Steps

### 1. Find Existing Rules

Use the Glob tool to find all hookify rule files:
```
pattern: ".claude/hookify.*.local.md"
```

If no rule files are found, show the user this message and stop:
```
No hookify rules configured yet. Use `/hookify` to create your first rule.
```
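
The command itself uses the Glob tool, but a minimal Python sketch can show which files the pattern matches. The helper `find_rule_files` and the sample file names are hypothetical, and the sketch assumes the pattern is resolved relative to the project root.

```python
import tempfile
from pathlib import Path


def find_rule_files(project_root):
    """Hypothetical helper: list hookify rule files under project_root."""
    # Assumption: the pattern is relative to the project root.
    # Sorting only keeps the order stable between runs.
    return sorted(Path(project_root).glob(".claude/hookify.*.local.md"))


# Demo in a throwaway directory with hypothetical file names.
with tempfile.TemporaryDirectory() as root:
    found_before = find_rule_files(root)  # no .claude directory yet
    claude_dir = Path(root) / ".claude"
    claude_dir.mkdir()
    (claude_dir / "hookify.warn-console-log.local.md").touch()
    (claude_dir / "notes.md").touch()  # does not match the pattern
    found_after = [path.name for path in find_rule_files(root)]

print(found_before)  # []
print(found_after)  # ['hookify.warn-console-log.local.md']
```

A missing `.claude` directory yields an empty list, which is the case that triggers the "No hookify rules configured yet" message.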

### 2. Read Current State

For each rule file:
- Read the file
- Extract the `name` and `enabled` fields from its frontmatter
- Add the rule's name and current state to the list of rules
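
The extraction can be sketched as a small line scanner. This is not a full YAML parser: it assumes the frontmatter sits between two `---` lines and that `name` and `enabled` are top-level `key: value` pairs. The helper `read_rule_state` and the sample rule text are hypothetical.

```python
def read_rule_state(text):
    """Hypothetical helper: return (name, enabled) from a rule's frontmatter."""
    lines = text.splitlines()
    if not lines or lines[0].strip() != "---":
        raise ValueError("missing frontmatter")

    fields = {}
    for line in lines[1:]:
        if line.strip() == "---":
            break  # end of frontmatter; ignore the rule body
        key, sep, value = line.partition(":")
        if sep:
            # The key is left unstripped so indented (nested) keys cannot
            # overwrite top-level ones. Quotes around the value are dropped.
            fields[key] = value.strip().strip("\"'")

    # Assumption: both fields are present; a missing one raises KeyError.
    return fields["name"], fields["enabled"].lower() == "true"


# Hypothetical rule file content.
sample = '---\nname: warn-console-log\nenabled: "false"\n---\nMessage body\n'
print(read_rule_state(sample))  # ('warn-console-log', False)
```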

### 3. Ask User Which Rules to Toggle

Use AskUserQuestion to let the user select the rules to toggle, with one option per rule. For example:

```json
{
  "questions": [
    {
      "question": "Which rules would you like to enable or disable?",
      "header": "Configure",
      "multiSelect": true,
      "options": [
        {
          "label": "warn-dangerous-rm (currently enabled)",
          "description": "Warns about rm -rf commands"
        },
        {
          "label": "warn-console-log (currently disabled)",
          "description": "Warns about console.log in code"
        },
        {
          "label": "require-tests (currently enabled)",
          "description": "Requires tests before stopping"
        }
      ]
    }
  ]
}
```

**Option format:**
- Label: `{rule-name} (currently {enabled|disabled})`
- Description: a brief summary of the rule's message or pattern
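
A minimal sketch of building that payload from a list of rules, assuming each rule is available as a `(name, enabled, description)` tuple. The tuple shape and the helper `build_question` are hypothetical; the payload keys are copied from the JSON example above.

```python
import json


def build_question(rules):
    """Hypothetical helper: build the AskUserQuestion payload for the rules."""
    options = []
    # Assumption: each rule is a (name, enabled, description) tuple.
    for name, enabled, description in rules:
        state = "enabled" if enabled else "disabled"
        options.append(
            {"label": f"{name} (currently {state})", "description": description}
        )
    return {
        "questions": [
            {
                "question": "Which rules would you like to enable or disable?",
                "header": "Configure",
                "multiSelect": True,
                "options": options,
            }
        ]
    }


payload = build_question(
    [
        ("warn-dangerous-rm", True, "Warns about rm -rf commands"),
        ("warn-console-log", False, "Warns about console.log in code"),
    ]
)
print(json.dumps(payload, indent=2))
```

Putting the state in the label shows the user what a selection will change, and lets the next step recover that state from the label alone.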

### 4. Parse User Selection

For each selected rule:
- Determine the current state (enabled or disabled) from the label
- Toggle the state: enabled → disabled, disabled → enabled
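
These two steps can be sketched with one regular expression, assuming each selection comes back as the exact label text from step 3. The names `LABEL` and `target_state` are hypothetical.

```python
import re

# Mirrors the label format: {rule-name} (currently {enabled|disabled})
LABEL = re.compile(r"(?P<name>.+) \(currently (?P<state>enabled|disabled)\)")


def target_state(label):
    """Hypothetical helper: return (rule name, new value for `enabled`)."""
    # Assumption: the selection is the unmodified option label.
    match = LABEL.fullmatch(label)
    if match is None:
        raise ValueError(f"unrecognized label: {label!r}")
    # Toggle: a currently disabled rule becomes enabled, and vice versa.
    return match["name"], match["state"] == "disabled"


print(target_state("warn-console-log (currently disabled)"))
# ('warn-console-log', True)
```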

### 5. Update Rule Files

For each rule to toggle:
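- Use the Read tool to get the file's current content
- Use the Edit tool to change `enabled: true` to `enabled: false` (or vice versa)
- Handle both unquoted (`enabled: true`) and quoted (`enabled: "true"`) values by matching the text exactly as it appears in the file
- If the same text also appears in the rule body, include an adjacent frontmatter line in `old_string` so the match is unique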

**Edit pattern for enabling:**
```
old_string: "enabled: false"
new_string: "enabled: true"
```

**Edit pattern for disabling:**
```
old_string: "enabled: true"
new_string: "enabled: false"
```
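
The two patterns above cover only unquoted values. As a sketch of the intended result for both forms, the function below swaps in a regular expression for the exact string match, keeps any quotes, and touches only the frontmatter. The names `ENABLED` and `set_enabled` and the sample text are hypothetical, and the frontmatter is assumed to end at the first line after the opening one that starts with `---`.

```python
import re

# Group 1 is the key prefix, group 2 is an optional quote that must also close.
ENABLED = re.compile(
    r"""^(enabled:[ \t]*)(["']?)(?:true|false)\2(?=\s*$)""", re.MULTILINE
)


def set_enabled(text, enabled):
    """Hypothetical helper: return text with the frontmatter flag rewritten."""
    # Assumption: the first "\n---" closes the frontmatter.
    head, sep, body = text.partition("\n---")
    value = "true" if enabled else "false"
    new_head, count = ENABLED.subn(rf"\g<1>\g<2>{value}\g<2>", head, count=1)
    if count == 0:
        raise ValueError("no enabled field in frontmatter")
    return new_head + sep + body


# Hypothetical rule whose body also contains the text "enabled: false".
rule = '---\nname: warn-console-log\nenabled: "false"\n---\nenabled: false\n'
print(set_enabled(rule, True))
```

Only the quoted frontmatter value changes; the matching text in the body is left alone.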

### 6. Confirm Changes

Show the user which rules were enabled, disabled, or left unchanged:

```
## Hookify Rules Updated

**Enabled:**
- warn-console-log

**Disabled:**
- warn-dangerous-rm

**Unchanged:**
- require-tests

Changes apply immediately - no restart needed
```
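
One way to derive those groups is to compare each rule's state before and after the edits. This sketch assumes both states are `{name: enabled}` dictionaries with the same keys and that empty groups are omitted; the helper `format_summary` is hypothetical.

```python
def format_summary(before, after):
    """Hypothetical helper: render the confirmation message."""
    groups = {"Enabled": [], "Disabled": [], "Unchanged": []}
    # Assumption: before and after map the same rule names to booleans.
    for name, was_enabled in before.items():
        if after[name] == was_enabled:
            groups["Unchanged"].append(name)
        elif after[name]:
            groups["Enabled"].append(name)
        else:
            groups["Disabled"].append(name)

    lines = ["## Hookify Rules Updated", ""]
    for title, names in groups.items():
        if names:  # assumption: skip headings that have no rules
            lines.append(f"**{title}:**")
            lines.extend(f"- {name}" for name in names)
            lines.append("")
    lines.append("Changes apply immediately - no restart needed")
    return "\n".join(lines)


summary = format_summary(
    {"warn-dangerous-rm": True, "warn-console-log": False, "require-tests": True},
    {"warn-dangerous-rm": False, "warn-console-log": True, "require-tests": True},
)
print(summary)
```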

## Important Notes

- Changes take effect on the next tool use; no restart is needed
- You can also edit the `.claude/hookify.*.local.md` files manually
- To remove a rule permanently, delete its `.local.md` file
- Use `/hookify:list` to see all configured rules

## Edge Cases

**No rules to configure:**
- Tell the user to create a rule with `/hookify` first

**User selects no rules:**
- Tell the user that no changes were made

**File read/write errors:**
- Report the specific error and the file it affects
- Suggest editing the file manually as a fallback
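
The three cases can be sketched as two early returns plus per-file error handling. The helper `apply_selection`, its `toggle` callback, and all message wording except the step 1 text are hypothetical.

```python
def apply_selection(rule_paths, selected_paths, toggle):
    """Hypothetical helper: apply toggles and return messages for the user."""
    if not rule_paths:
        return [
            "No hookify rules configured yet. "
            "Use `/hookify` to create your first rule."
        ]
    if not selected_paths:
        return ["No rules selected; no changes were made."]

    messages = []
    for path in selected_paths:
        try:
            toggle(path)  # hypothetical callback that rewrites one rule file
        except OSError as err:
            # Report the specific error and suggest manual editing.
            messages.append(f"Could not update {path}: {err}. Edit it manually.")
        else:
            messages.append(f"Updated {path}")
    return messages


def demo_toggle(path):
    """Stand-in callback that fails for one hypothetical file."""
    if path == ".claude/hookify.dangerous-rm.local.md":
        raise PermissionError("permission denied")


paths = [
    ".claude/hookify.dangerous-rm.local.md",
    ".claude/hookify.console-log.local.md",
]
results = apply_selection(paths, paths, demo_toggle)
print("\n".join(results))
```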
