---
description: Get help with the hookify plugin
allowed-tools: ["Read"]
---

# Hookify Plugin Help

Explain how the hookify plugin works and how to use it.

## Overview

The hookify plugin makes it easy to create custom hooks that prevent unwanted behaviors. Instead of editing `hooks.json` files, users create simple markdown configuration files that define patterns to watch for.

## How It Works

### 1. Hook System

Hookify installs generic hooks that run on these events:
- **PreToolUse**: Before any tool executes (Bash, Edit, Write, etc.)
- **PostToolUse**: After a tool executes
- **Stop**: When Claude wants to stop working
- **UserPromptSubmit**: When the user submits a prompt

These hooks read the rule files matching `.claude/hookify.*.local.md` and check whether any rule matches the current operation.
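
To see which files fit that naming convention, a minimal sketch of the lookup could look like this. The helper name `find_rule_files` is hypothetical, and it assumes `.claude/` sits directly under the project directory; hookify's own loader may differ.

```python
from pathlib import Path


def find_rule_files(project_dir):
    """Return files matching .claude/hookify.*.local.md, sorted by path."""
    # Hypothetical helper; assumes .claude/ is directly under project_dir.
    claude_dir = Path(project_dir) / ".claude"
    if not claude_dir.is_dir():
        return []
    return sorted(claude_dir.glob("hookify.*.local.md"))


if __name__ == "__main__":
    # Print the rule file names found under the current directory.
    for rule_path in find_rule_files("."):
        print(rule_path.name)
```

A file such as `.claude/hookify.my-rule.md` lacks the `.local.md` suffix, so this glob skips it.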

### 2. Configuration Files

Users create rules in `.claude/hookify.{rule-name}.local.md` files:

```markdown
---
name: warn-dangerous-rm
enabled: true
event: bash
pattern: rm\s+-rf
---

⚠️ **Dangerous rm command detected!**

This command could delete important files. Please verify the path.
```

**Key fields:**
- `name`: Unique identifier for the rule
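- `enabled`: `true` to activate the rule, `false` to deactivate it
- `event`: `bash`, `file`, `stop`, `prompt`, or `all`
- `pattern`: Regex pattern to match
- `action`: `block` (prevent execution) or `warn` (show the message but allow)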

The message body is what Claude sees when the rule triggers.
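
One way to picture how the fields and the body work together is the sketch below. The names `parse_rule` and `check` are hypothetical, the parser assumes flat `key: value` frontmatter, and using `re.search` against the command text is an assumption rather than a description of hookify's code.

```python
import re

# Raw string so the backslash in the pattern is kept as written.
RULE_TEXT = r"""---
name: warn-dangerous-rm
enabled: true
event: bash
pattern: rm\s+-rf
---

This command could delete important files. Please verify the path.
"""


def parse_rule(text):
    """Split a rule into (fields, message). Hypothetical; assumes flat key: value lines."""
    _, frontmatter, body = text.split("---\n", 2)
    fields = {}
    for line in frontmatter.splitlines():
        key, _, value = line.partition(":")
        fields[key.strip()] = value.strip()
    return fields, body.strip()


def check(text, event, target):
    """Return the message if the rule fires for this event and text, else None."""
    fields, message = parse_rule(text)
    if fields["enabled"] != "true":
        return None
    if fields["event"] not in (event, "all"):
        return None
    # Assumption: the pattern may match anywhere in the target text.
    return message if re.search(fields["pattern"], target) else None


print(check(RULE_TEXT, "bash", "rm -rf /tmp/test"))  # prints the message body
print(check(RULE_TEXT, "bash", "ls -la"))  # None
```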

### 3. Creating Rules

**Option A: Use the /hookify command**
```
/hookify Don't use console.log in production files
```

This analyzes your request and creates the appropriate rule file.

**Option B: Create manually**

Create `.claude/hookify.my-rule.local.md` with the format above.

**Option C: Analyze conversation**
```
/hookify
```

Without arguments, hookify analyzes the recent conversation to find behaviors you want to prevent.

## Available Commands

- **`/hookify`** - Create hooks from conversation analysis or explicit instructions
- **`/hookify:help`** - Show this help (what you're reading now)
- **`/hookify:list`** - List all configured hooks
- **`/hookify:configure`** - Enable/disable existing hooks interactively

## Example Use Cases

**Prevent dangerous commands:**
```markdown
---
name: block-chmod-777
enabled: true
event: bash
pattern: chmod\s+777
action: block
---

Don't use chmod 777 - it's a security risk. Use specific permissions instead.
```

**Warn about debugging code:**
```markdown
---
name: warn-console-log
enabled: true
event: file
pattern: console\.log\(
---

`console.log` detected. Remember to remove debug logging before committing.
```

**Require tests before stopping:**
```markdown
---
name: require-tests
enabled: true
event: stop
pattern: .*
---

Did you run tests before finishing? Make sure `npm test` or equivalent was executed.
```

## Pattern Syntax

Use Python regex syntax:
- `\s` - whitespace
- `\.` - literal dot
- `|` - OR
- `+` - one or more of the preceding item
- `*` - zero or more of the preceding item
- `\d` - digit
- `[abc]` - character class (any one of `a`, `b`, or `c`)

**Examples:**
- `rm\s+-rf` - matches "rm -rf"
- `console\.log\(` - matches "console.log("
- `(eval|exec)\(` - matches "eval(" or "exec("
- `\.env$` - matches file paths ending in ".env"
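
Before saving a rule, it can help to try each pattern against one string that should match and one that should not. A small sketch with Python's `re` module, where the sample strings and the `matches` helper are made up for illustration and `re.search` is assumed as the matching call:

```python
import re

# (pattern, text that should match, text that should not); sample texts are illustrative.
CASES = [
    (r"rm\s+-rf", "rm -rf /tmp/test", "rm notes.txt"),
    (r"console\.log\(", 'console.log("hi")', "console_log("),
    (r"(eval|exec)\(", "exec(code)", "evaluate(code)"),
    (r"\.env$", "config/.env", ".env.example"),
]


def matches(pattern, text):
    """Hypothetical helper: True if the pattern occurs anywhere in the text."""
    return re.search(pattern, text) is not None


for pattern, hit, miss in CASES:
    # Each line prints the pattern followed by True False.
    print(pattern, matches(pattern, hit), matches(pattern, miss))
```

Near misses are worth testing too: `rm\s+-rf` does not match `rm -fr`, so a rule meant to catch both orders needs something like `rm\s+-(rf|fr)`.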

## Important Notes

**No Restart Needed**: Hookify rules (`.local.md` files) take effect immediately on the next tool use. The hookify hooks are already loaded and read your rules dynamically.

**Block or Warn**: A rule can either `block` an operation (prevent execution) or `warn` about it (show the message but allow execution). Set `action: block` or `action: warn` in the rule's frontmatter.

**Rule Files**: Keep rules in `.claude/hookify.*.local.md`. These files should be git-ignored; add that pattern to `.gitignore` if needed.

**Disable Rules**: Set `enabled: false` in the frontmatter or delete the file.
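
The effect of `action` and `enabled` on an operation can be sketched as a small decision function. The name `decide` and the dictionary layout are hypothetical, and a missing `action` is treated as `warn`.

```python
def decide(rule):
    """Return (allowed, messages) for a rule whose pattern already matched (hypothetical helper)."""
    # A disabled rule contributes nothing.
    if not rule["enabled"]:
        return True, []
    # action defaults to "warn", and "block" stops the operation.
    blocked = rule.get("action", "warn") == "block"
    return not blocked, [rule["message"]]


warn_rule = {"enabled": True, "action": "warn", "message": "Verify the path."}
block_rule = {"enabled": True, "action": "block", "message": "Don't use chmod 777."}

print(decide(warn_rule))  # (True, ['Verify the path.'])
print(decide(block_rule)[0])  # False
```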

## Troubleshooting

**Hook not triggering:**
- Check that the rule file is in the `.claude/` directory
- Verify `enabled: true` is set in the frontmatter
- Confirm the pattern is a valid regex
- Test the pattern (the `r` prefix keeps backslashes intact): `python3 -c "import re; print(re.search(r'your_pattern', 'test_text'))"`
- Rules take effect immediately, so a restart is not needed
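
The location, `enabled`, and regex checks can be scripted. A rough sketch, assuming each field sits unquoted on its own line; `diagnose` is a hypothetical name and not part of hookify:

```python
import re
import sys
from pathlib import Path


def diagnose(path):
    """Hypothetical helper: list likely reasons a rule file is not triggering."""
    path = Path(path).resolve()
    problems = []
    if path.parent.name != ".claude":
        problems.append("file is not in .claude/")
    if not path.match("hookify.*.local.md"):
        problems.append("name does not match hookify.*.local.md")

    # Assumption: fields are unquoted and each sits on its own line.
    text = path.read_text(encoding="utf-8")
    if not re.search(r"^enabled:[ \t]*true[ \t]*$", text, re.MULTILINE):
        problems.append("enabled is not true")
    found = re.search(r"^pattern:[ \t]*(.+)$", text, re.MULTILINE)
    if found is not None:
        try:
            re.compile(found.group(1))  # raises re.error on invalid syntax
        except re.error as exc:
            problems.append(f"invalid regex: {exc}")
    return problems


if __name__ == "__main__" and len(sys.argv) > 1:
    # Report problems for the rule file passed as the first argument.
    print(diagnose(sys.argv[1]) or "no problems found")
```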

**Import errors:**
- Check that Python 3 is available: `python3 --version`
- Verify the hookify plugin is installed correctly

**Pattern not matching:**
- Test the regex separately, outside the rule file
- Check for escaping issues: use unquoted patterns in YAML, since double-quoted YAML strings treat backslashes as escapes
- Try a simpler pattern first, then refine it
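
Escaping problems come from a backslash being consumed before the regex engine sees it. The sketch below shows the effect with Python string literals as a stand-in for YAML quoting (both read `\b` in an escaped string as a backspace character); the pattern and sample text are made up for illustration.

```python
import re

text = "please rm the file"  # illustrative sample

escaped = "\brm\b"  # each \b becomes a backspace character before re sees it
raw = r"\brm\b"  # backslashes survive, so \b means word boundary

print(re.search(escaped, text))  # None
print(re.search(raw, text).group())  # rm
```

Printing `repr(pattern)` is a quick way to see which characters actually reached the regex engine.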

## Getting Started

1. Create your first rule:
   ```
   /hookify Warn me when I try to use rm -rf
   ```

2. Try to trigger it:
   - Ask Claude to run `rm -rf /tmp/test`
   - You should see the warning

4. Refine the rule by editing `.claude/hookify.warn-rm.local.md`

5. Create more rules as you encounter unwanted behaviors

For more examples, check the `${CLAUDE_PLUGIN_ROOT}/examples/` directory.
