---
description: Create hooks that prevent unwanted behaviors, based on conversation analysis or explicit instructions
argument-hint: Optional specific behavior to address
allowed-tools: ["Read", "Write", "AskUserQuestion", "Task", "Grep", "TodoWrite", "Skill"]
---

# Hookify - Create Hooks from Unwanted Behaviors

**FIRST: Load the hookify:writing-rules skill** using the Skill tool to understand the rule file format and syntax.

Create hook rules that prevent problematic behaviors, using either analysis of the conversation or explicit user instructions.

## Your Task

Help the user create hookify rules by following these steps:

### Step 1: Gather Behavior Information

**If $ARGUMENTS is provided:**
- The user has given specific instructions: `$ARGUMENTS`
- Still analyze the recent conversation (last 10-15 user messages) for additional context
- Look for examples of the behavior occurring

**If $ARGUMENTS is empty:**
- Launch the conversation-analyzer agent to find problematic behaviors
- The agent scans user prompts for frustration signals
- The agent returns structured findings

**To analyze the conversation:**
Use the Task tool to launch the conversation-analyzer agent, which these parameters run as a `general-purpose` subagent with an analysis prompt:
```
{
  "subagent_type": "general-purpose",
  "description": "Analyze conversation for unwanted behaviors",
  "prompt": "You are analyzing a Claude Code conversation to find behaviors the user wants to prevent.

Read user messages in the current conversation and identify:
1. Explicit requests to avoid something (\"don't do X\", \"stop doing Y\")
2. Corrections or reversions (user fixing Claude's actions)
3. Frustrated reactions (\"why did you do X?\", \"I didn't ask for that\")
4. Repeated issues (same problem multiple times)

For each issue found, extract:
- What tool was used (Bash, Edit, Write, etc.)
- Specific pattern or command
- Why it was problematic
- User's stated reason

Return findings as a structured list with:
- category: Type of issue
- tool: Which tool was involved
- pattern: Regex or literal pattern to match
- context: What happened
- severity: high/medium/low

Focus on the most recent issues (last 20-30 messages). Don't go back further unless explicitly asked."
}
```
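
Because `pattern` may come back as either a regex or a literal string, findings may need cleanup before they are shown to the user. A minimal sketch, assuming a hypothetical `Finding` record with the five fields from the prompt and a hypothetical `usable_findings` helper; treating any pattern that fails to compile as a literal is also an assumption:

```python
import re
from typing import NamedTuple

SEVERITY_RANK = {"high": 0, "medium": 1, "low": 2}


class Finding(NamedTuple):
    """Hypothetical record mirroring the fields the prompt asks for."""
    category: str
    tool: str
    pattern: str
    context: str
    severity: str


def usable_findings(findings):
    """Hypothetical helper: drop bad severities, escape literals, sort high first."""
    kept = []
    for finding in findings:
        if finding.severity not in SEVERITY_RANK:
            continue
        try:
            re.compile(finding.pattern)
        except re.error:
            # Assumption: a pattern that does not compile was meant literally.
            finding = finding._replace(pattern=re.escape(finding.pattern))
        kept.append(finding)
    return sorted(kept, key=lambda f: SEVERITY_RANK[f.severity])


findings = [
    Finding("debug code", "Edit", "console.log(", "left debug output", "low"),
    Finding("destructive", "Bash", r"rm\s+-rf", "deleted a folder", "high"),
]
for finding in usable_findings(findings):
    print(finding.severity, finding.pattern)
```

Sorting by severity puts the most serious issues first, which matters when only a few can be offered as options.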

### Step 2: Present Findings to User

After gathering behaviors (from the arguments or the agent), present them to the user with AskUserQuestion:

**Question 1: Which behaviors to hookify?**
- Header: "Create Rules"
- multiSelect: true
- Options: List each detected behavior (max 4)
  - Label: Short description (e.g., "Block rm -rf")
  - Description: Why it's problematic

**Question 2: For each selected behavior, ask about action:**
- "Should this block the operation or just warn?"
- Options:
  - "Just warn" (action: warn - shows message but allows)
  - "Block operation" (action: block - prevents execution)

**Question 3: Ask for example patterns:**
- "What patterns should trigger this rule?"
- Show the detected patterns
- Let the user refine them or add more
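
The first two questions can be sketched as data: cap the behavior list at four options, then map the user's answer to an `action` value. The dictionary keys are the ones AskUserQuestion uses for a question, and the `behavior_question` helper is hypothetical:

```python
MAX_OPTIONS = 4

# Answers from Question 2 mapped to the rule's action field.
ACTION_BY_ANSWER = {"Just warn": "warn", "Block operation": "block"}


def behavior_question(behaviors):
    """Hypothetical helper; behaviors is a list of (label, description) pairs."""
    return {
        "question": "Which behaviors to hookify?",
        "header": "Create Rules",
        "multiSelect": True,
        "options": [
            {"label": label, "description": description}
            for label, description in behaviors[:MAX_OPTIONS]
        ],
    }


question = behavior_question([("Block rm -rf", "Can delete files irreversibly")])
print(question["options"][0]["label"])  # Block rm -rf
print(ACTION_BY_ANSWER["Just warn"])  # warn
```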

### Step 3: Generate Rule Files

For each confirmed behavior, create a `.claude/hookify.{rule-name}.local.md` file:

**Rule naming convention:**
- Use kebab-case
- Be descriptive: `block-dangerous-rm`, `warn-console-log`, `require-tests-before-stop`
- Start with an action verb: block, warn, prevent, or require
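
The naming convention can be checked mechanically. A minimal sketch with a hypothetical `rule_path` helper, assuming each kebab-case segment contains only lowercase letters and digits:

```python
import re

# An action verb followed by one or more kebab-case segments.
# Assumption: segments use only lowercase letters and digits.
RULE_NAME = re.compile(r"(?:block|warn|prevent|require)(?:-[a-z0-9]+)+")


def rule_path(name):
    """Hypothetical helper: validate a rule name and build its relative path."""
    if not RULE_NAME.fullmatch(name):
        raise ValueError(f"not a verb-first kebab-case name: {name!r}")
    return f".claude/hookify.{name}.local.md"


print(rule_path("warn-console-log"))  # .claude/hookify.warn-console-log.local.md
```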

**File format:**
```markdown
---
name: {rule-name}
enabled: true
event: {bash|file|stop|prompt|all}
pattern: {regex pattern}
action: {warn|block}
---

{Message to show Claude when rule triggers}
```
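
Filling in this template can be sketched as a small function that rejects bad values before anything is written. The `render_rule` helper is hypothetical, and it writes the pattern unquoted, as the template does:

```python
import re

EVENTS = {"bash", "file", "stop", "prompt", "all"}
ACTIONS = {"warn", "block"}


def render_rule(name, event, pattern, message, action="warn"):
    """Hypothetical helper: return the text of a single-pattern rule file."""
    if event not in EVENTS:
        raise ValueError(f"unknown event: {event}")
    if action not in ACTIONS:
        raise ValueError(f"unknown action: {action}")
    re.compile(pattern)  # Raises re.error if the regex is invalid.
    lines = [
        "---",
        f"name: {name}",
        "enabled: true",
        f"event: {event}",
        f"pattern: {pattern}",
        f"action: {action}",
        "---",
        "",
        message,
    ]
    return "\n".join(lines) + "\n"


text = render_rule("warn-console-log", "file", r"console\.log\(", "Remove debug logging.")
print(text)
```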

**Action values:**
- `warn`: Show message but allow operation (default)
- `block`: Prevent operation or stop session

**For more complex rules (multiple conditions):**
```markdown
---
name: {rule-name}
enabled: true
event: file
conditions:
  - field: file_path
    operator: regex_match
    pattern: \.env$
  - field: new_text
    operator: contains
    pattern: API_KEY
---

{Warning message}
```
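
To see how such a rule might be evaluated, here is a minimal sketch covering the two operators used in this template. It assumes that all conditions must match (AND) and that `regex_match` behaves like `re.search`; the helper names are hypothetical and this is not the plugin's engine:

```python
import re


def condition_matches(condition, tool_input):
    """Hypothetical helper: evaluate one condition against the tool input."""
    value = tool_input.get(condition["field"], "")
    operator, pattern = condition["operator"], condition["pattern"]
    if operator == "regex_match":
        # Assumption: the regex may match anywhere in the value.
        return re.search(pattern, value) is not None
    if operator == "contains":
        return pattern in value
    raise ValueError(f"unsupported operator: {operator}")


def rule_matches(conditions, tool_input):
    """Assumption: every condition must match for the rule to trigger."""
    return all(condition_matches(c, tool_input) for c in conditions)


conditions = [
    {"field": "file_path", "operator": "regex_match", "pattern": r"\.env$"},
    {"field": "new_text", "operator": "contains", "pattern": "API_KEY"},
]
print(rule_matches(conditions, {"file_path": "app/.env", "new_text": "API_KEY=x"}))  # True
print(rule_matches(conditions, {"file_path": "app/.env", "new_text": "DEBUG=1"}))  # False
```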

### Step 4: Create Files and Confirm

**IMPORTANT**: Create rule files in the `.claude/` folder of the current working directory (where Claude Code was started), NOT in the plugin directory.

1. Check whether a `.claude/` directory exists in the current working directory
   - If not, create it first with: `mkdir -p .claude`

2. Use the Write tool to create each `.claude/hookify.{name}.local.md` file
   - Use a path relative to the current working directory: `.claude/hookify.{name}.local.md`
   - The path must resolve to the project's `.claude/` directory, not the plugin's

3. Show the user what was created:
   ```
   Created 3 hookify rules:
   - .claude/hookify.dangerous-rm.local.md
   - .claude/hookify.console-log.local.md
   - .claude/hookify.sensitive-files.local.md

   These rules will trigger on:
   - dangerous-rm: Bash commands matching "rm -rf"
   - console-log: Edits adding console.log statements
   - sensitive-files: Edits to .env or credentials files
   ```

4. List the files to verify they were created in the correct location

5. Inform the user: **"Rules are active immediately - no restart needed!"**

   The hookify hooks are already loaded and will read the new rules on the next tool use.
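
The create-and-verify steps above can be sketched as follows. The `write_rule` and `list_rules` helpers are hypothetical stand-ins for the Write tool and a directory listing, and the demo uses a temporary directory in place of the real project root:

```python
import tempfile
from pathlib import Path


def write_rule(project_dir, name, content):
    """Hypothetical helper: write a rule under the project's .claude/ folder."""
    claude_dir = Path(project_dir) / ".claude"
    claude_dir.mkdir(parents=True, exist_ok=True)  # Equivalent to mkdir -p.
    path = claude_dir / f"hookify.{name}.local.md"
    path.write_text(content, encoding="utf-8")
    return path


def list_rules(project_dir):
    """Hypothetical helper: list rule file names to confirm their location."""
    claude_dir = Path(project_dir) / ".claude"
    return sorted(p.name for p in claude_dir.glob("hookify.*.local.md"))


# Assumption: a temporary directory stands in for Path.cwd().
with tempfile.TemporaryDirectory() as project:
    write_rule(project, "warn-console-log", "---\nname: warn-console-log\n---\n")
    created = list_rules(project)
print(created)  # ['hookify.warn-console-log.local.md']
```

Taking the project root as an explicit argument makes it harder to write into the plugin's directory by accident.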

## Event Types Reference

- **bash**: Matches Bash tool commands
- **file**: Matches the Edit, Write, and MultiEdit tools
- **stop**: Matches when the agent wants to stop (use for completion checks)
- **prompt**: Matches when the user submits a prompt
- **all**: Matches all events
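
For tool calls, this reference amounts to a lookup from tool name to event type. A minimal sketch with hypothetical names, covering the tools listed above:

```python
# Tool names mapped to the event types listed in this reference.
TOOL_EVENTS = {"Bash": "bash", "Edit": "file", "Write": "file", "MultiEdit": "file"}


def rule_applies_to_tool(rule_event, tool_name):
    """Hypothetical helper: should a rule be checked for this tool call?"""
    if rule_event == "all":
        return True
    return TOOL_EVENTS.get(tool_name) == rule_event


print(rule_applies_to_tool("file", "MultiEdit"))  # True
print(rule_applies_to_tool("bash", "Write"))  # False
```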

## Pattern Writing Tips

**Bash patterns:**
- Match dangerous commands: `rm\s+-rf|chmod\s+777|dd\s+if=`
- Match specific tools: `npm\s+install\s+|pip\s+install`
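
Running the Bash patterns against sample commands shows where they stop matching. A quick sketch, assuming patterns are applied with `re.search`; the commands and the `hits` helper are made up for illustration:

```python
import re

DANGEROUS = r"rm\s+-rf|chmod\s+777|dd\s+if="
INSTALLS = r"npm\s+install\s+|pip\s+install"


def hits(pattern, command):
    """Hypothetical helper; assumes a match anywhere in the command counts."""
    return re.search(pattern, command) is not None


print(hits(DANGEROUS, "chmod 777 run.sh"))  # True
print(hits(DANGEROUS, "chmod -R 777 dist"))  # False: a flag sits between the words
print(hits(INSTALLS, "npm install lodash"))  # True
print(hits(INSTALLS, "npm install"))  # False: the trailing \s+ needs whitespace
```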

**File patterns:**
- Match code patterns: `console\.log\(|eval\(|innerHTML\s*=`
- Match file paths (in a `file_path` condition): `\.env$|\.git/|node_modules/`
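
The file patterns are worth testing for both false positives and misses. A quick sketch, assuming patterns are applied with `re.search`; the sample strings and the `hits` helper are made up for illustration:

```python
import re

CODE = r"console\.log\(|eval\(|innerHTML\s*="
PATHS = r"\.env$|\.git/|node_modules/"


def hits(pattern, text):
    """Hypothetical helper; assumes a match anywhere in the text counts."""
    return re.search(pattern, text) is not None


print(hits(CODE, "el.innerHTML = html"))  # True
print(hits(CODE, "model.eval()"))  # True: any call ending in eval( matches
print(hits(PATHS, "config/.env"))  # True
print(hits(PATHS, "config/.env.local"))  # False: $ anchors to the end of the path
```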

**Stop patterns:**
- Check for missing steps by inspecting the transcript or the completion criteria
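
A stop check usually needs to fire when something is absent, while a regex fires when something is present. One way to bridge this is a negative lookahead anchored at the start of the text. A minimal sketch, assuming the transcript is available as one string and that `pytest` and `npm test` are the project's test commands:

```python
import re

# Matches (an empty string at the start) only if no test command appears anywhere.
# Assumption: pytest and npm test are the commands that count as running tests.
NO_TESTS_RUN = re.compile(r"\A(?![\s\S]*(?:pytest|npm\s+test))")


def tests_missing(transcript):
    """Hypothetical helper: True when the transcript shows no test command."""
    return NO_TESTS_RUN.search(transcript) is not None


print(tests_missing("edited app.py\ndone"))  # True
print(tests_missing("edited app.py\nran pytest -q\ndone"))  # False
```

The `[\s\S]*` lets the lookahead span newlines without needing a regex flag.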

## Example Workflow

**User says**: "/hookify Don't use rm -rf without asking me first"

**Your response**:
1. Analyze: The user does not want `rm -rf` run without being asked first
2. Ask: "Should I block this command or just warn you?"
3. User selects: "Just warn"
4. Create `.claude/hookify.dangerous-rm.local.md`:
   ```markdown
   ---
   name: warn-dangerous-rm
   enabled: true
   event: bash
   pattern: rm\s+-rf
   action: warn
   ---

   ⚠️ **Dangerous rm command detected**

   You requested to be warned before using rm -rf.
   Please verify the path is correct.
   ```
5. Confirm: "Created hookify rule. It's active immediately - try triggering it!"
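
The pattern in this example only catches the exact `-rf` spelling. As a sketch of a broader alternative (a hypothetical pattern, not part of the original rule, assuming `re.search` semantics), compare the two on a few made-up commands:

```python
import re

ORIGINAL = r"rm\s+-rf"
# Hypothetical broader pattern: one flag cluster containing rf or fr.
BROADER = r"\brm\s+-[a-zA-Z]*(?:rf|fr)"

results = {
    command: (bool(re.search(ORIGINAL, command)), bool(re.search(BROADER, command)))
    for command in ["rm -rf build", "rm -fr build", "rm -vrf build", "rm -r -f build"]
}
for command, (original_hit, broader_hit) in results.items():
    print(command, original_hit, broader_hit)
```

The broader pattern also catches `-fr` and `-vrf`, but both miss separated flags such as `rm -r -f`, so confirm the variants that matter with the user.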

## Important Notes

- **No restart needed**: Rules take effect immediately on the next tool use
- **File location**: Create files in the project's `.claude/` directory (current working directory), NOT the plugin's `.claude/`
- **Regex syntax**: Use Python regex syntax, written as in a raw string; backslashes need no extra escaping in unquoted YAML values
- **Action types**: Rules can `warn` (default) or `block` operations
- **Testing**: Test rules immediately after creating them
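
The raw-string advice matters because an extra layer of escape processing can silently change a pattern. A small sketch using a made-up `sudo` pattern:

```python
import re

raw = r"\bsudo\b"  # The regex engine sees \b, a word boundary.
cooked = "\bsudo\b"  # Python turns each \b into a backspace character first.

print(re.search(raw, "sudo ls") is not None)  # True
print(re.search(cooked, "sudo ls") is not None)  # False
```

Double-quoted YAML strings also process backslash escapes, including `\b`, so leaving the pattern unquoted avoids the same problem.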

## Troubleshooting

**If rule file creation fails:**
1. Check the current working directory with `pwd`
2. Ensure the `.claude/` directory exists (create it with `mkdir -p .claude` if needed)
3. Use an absolute path if needed: `{cwd}/.claude/hookify.{name}.local.md`
4. Verify the file was created using Glob or `ls`

**If a rule doesn't trigger after creation:**
1. Verify the file is in the project's `.claude/`, not the plugin's
2. Open the file with the Read tool and confirm the pattern is correct
3. Test the pattern (prints `None` when there is no match): `python3 -c "import re; print(re.search(r'pattern', 'test text'))"`
4. Verify that the frontmatter has `enabled: true`
5. Remember that rules take effect immediately, so a restart is not the fix
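
The pattern and `enabled` checks can be combined into one script. A minimal sketch with a hypothetical `diagnose` helper; it assumes a flat, single-pattern rule with unquoted values and is not a full YAML parser:

```python
import re


def diagnose(rule_text, sample):
    """Hypothetical helper: return a list of likely reasons a rule is not firing."""
    lines = rule_text.splitlines()
    if not lines or lines[0] != "---" or "---" not in lines[1:]:
        return ["missing frontmatter delimiters"]
    fields = {}
    for line in lines[1:lines.index("---", 1)]:
        # Assumption: flat "key: value" lines with unquoted values.
        key, _, value = line.partition(":")
        fields[key.strip()] = value.strip()

    problems = []
    if fields.get("enabled") != "true":
        problems.append("enabled is not true")
    pattern = fields.get("pattern")
    if not pattern:
        problems.append("no pattern field")
    else:
        try:
            if re.search(pattern, sample) is None:
                problems.append("pattern does not match the sample")
        except re.error as exc:
            problems.append(f"invalid regex: {exc}")
    return problems


rule = "---\nname: warn-dangerous-rm\nenabled: false\npattern: rm\\s+-rf\n---\n\nCareful.\n"
print(diagnose(rule, "rm -rf build"))  # ['enabled is not true']
```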

**If blocking seems too strict:**
1. Change `action: block` to `action: warn` in the rule file
2. Or adjust the pattern to be more specific
3. Changes take effect on next tool use
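
Narrowing a pattern can keep a block in place for the risky cases only. A sketch assuming the user cares about absolute and home-directory paths (a hypothetical policy) and that patterns are applied with `re.search`:

```python
import re

STRICT = r"rm\s+-rf"
# Hypothetical narrower pattern: only targets starting with / or ~.
NARROW = r"rm\s+-rf\s+[/~]"


def blocked(pattern, command):
    """Hypothetical helper: True if a block rule with this pattern would fire."""
    return re.search(pattern, command) is not None


print(blocked(STRICT, "rm -rf build"), blocked(NARROW, "rm -rf build"))  # True False
print(blocked(STRICT, "rm -rf ~/data"), blocked(NARROW, "rm -rf ~/data"))  # True True
```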

Use TodoWrite to track your progress through the steps.
