---
description: List all configured hookify rules
allowed-tools: ["Glob", "Read", "Skill"]
---

# List Hookify Rules

**Load the hookify:writing-rules skill first** to understand the rule format.

Show all configured hookify rules in the project.

## Steps

1. Use the Glob tool to find all hookify rule files:
   ```
   pattern: ".claude/hookify.*.local.md"
   ```

2. For each file found:
   - Use the Read tool to read the file
   - Extract the frontmatter fields: `name`, `enabled`, `event`, `pattern`
   - Extract a message preview (the first 100 characters of the message)

3. Present the results in a table:
   ```
   ## Configured Hookify Rules

   | Name | Enabled | Event | Pattern | File |
   |------|---------|-------|---------|------|
   | warn-dangerous-rm | ✅ Yes | bash | rm\s+-rf | hookify.dangerous-rm.local.md |
   | warn-console-log | ✅ Yes | file | console\.log\( | hookify.console-log.local.md |
   | check-tests | ❌ No | stop | .* | hookify.require-tests.local.md |

   **Total**: 3 rules (2 enabled, 1 disabled)
   ```

4. For each rule, show a brief preview:
   ```
   ### warn-dangerous-rm
   **Event**: bash
   **Pattern**: `rm\s+-rf`
   **Message**: "⚠️ **Dangerous rm command detected!** This command could delete..."

   **Status**: ✅ Active
   **File**: .claude/hookify.dangerous-rm.local.md
   ```

5. Add helpful footer:
```
---

To modify a rule: Edit the .local.md file directly
To disable a rule: Set `enabled: false` in frontmatter
To enable a rule: Set `enabled: true` in frontmatter
To delete a rule: Remove the .local.md file
To create a rule: Use `/hookify` command

**Remember**: Changes take effect immediately - no restart needed
```
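
For reference only, steps 1 to 3 can be sketched in Python; the command itself works through the Glob and Read tools. This is a minimal sketch, not the plugin's own parser. It assumes the frontmatter is flat `key: value` lines between two `---` lines, that the message is everything after the frontmatter, and that a rule counts as enabled unless `enabled` is `false`. The helper names `parse_rule`, `find_rules`, and `render_table` are hypothetical.

```python
from pathlib import Path

PREVIEW_LEN = 100  # preview length from step 2


def parse_rule(path):
    """Hypothetical helper: read one rule file into a dict."""
    lines = path.read_text(encoding="utf-8").splitlines()
    fields, body = {}, lines
    # Assumption: flat `key: value` frontmatter between two `---` lines.
    if lines and lines[0] == "---" and "---" in lines[1:]:
        end = lines.index("---", 1)
        for line in lines[1:end]:
            key, sep, value = line.partition(":")
            if sep:
                fields[key.strip()] = value.strip()
        body = lines[end + 1:]
    return {
        "name": fields.get("name", ""),
        # Assumption: a rule is enabled unless explicitly set to false.
        "enabled": fields.get("enabled", "true").lower() != "false",
        "event": fields.get("event", ""),
        "pattern": fields.get("pattern", ""),
        # Assumption: the message is all text after the frontmatter.
        "preview": "\n".join(body).strip()[:PREVIEW_LEN],
        "file": path.name,
    }


def find_rules(root):
    """Hypothetical helper: parse every file matching the step 1 pattern."""
    paths = sorted(Path(root).glob(".claude/hookify.*.local.md"))
    return [parse_rule(p) for p in paths]


def render_table(rules):
    """Hypothetical helper: build the step 3 table and total line."""
    out = [
        "| Name | Enabled | Event | Pattern | File |",
        "|------|---------|-------|---------|------|",
    ]
    for rule in rules:
        status = "✅ Yes" if rule["enabled"] else "❌ No"
        # Escape `|` so regex alternation does not split the table cell.
        pattern = rule["pattern"].replace("|", "\\|")
        cells = [rule["name"], status, rule["event"], pattern, rule["file"]]
        out.append("| " + " | ".join(cells) + " |")
    enabled = sum(rule["enabled"] for rule in rules)
    disabled = len(rules) - enabled
    out.append("")
    out.append(f"**Total**: {len(rules)} rules ({enabled} enabled, {disabled} disabled)")
    return "\n".join(out)
```

Calling `render_table(find_rules("."))` from the project root would build the table. Escaping `|` matters because a pattern such as `foo|bar` would otherwise add an extra column to its row.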

## If No Rules Found

If no hookify rules exist:

```
## No Hookify Rules Configured

You haven't created any hookify rules yet.

To get started:
1. Use `/hookify` to analyze conversation and create rules
2. Or manually create `.claude/hookify.my-rule.local.md` files
3. See `/hookify:help` for documentation

Example:
```
/hookify Warn me when I use console.log
```

Check `${CLAUDE_PLUGIN_ROOT}/examples/` for example rule files.
```
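
For reference only, this sketch shows what creating a rule file by hand involves: a file name that matches `.claude/hookify.*.local.md`, the four frontmatter fields this command reads, and a message. The `write_rule` helper and the message text are hypothetical, and the layout (flat frontmatter followed by the message) is an assumption; the hookify:writing-rules skill describes the actual format.

```python
import tempfile
from pathlib import Path


def write_rule(root, slug, name, event, pattern, message):
    """Hypothetical helper: create .claude/hookify.<slug>.local.md under root."""
    path = Path(root) / ".claude" / f"hookify.{slug}.local.md"
    path.parent.mkdir(parents=True, exist_ok=True)
    # Assumption: flat frontmatter with these four fields, then the message.
    lines = [
        "---",
        f"name: {name}",
        "enabled: true",
        f"event: {event}",
        f"pattern: {pattern}",
        "---",
        "",
        message,
        "",
    ]
    # Mode "x" raises FileExistsError instead of overwriting an existing rule.
    with path.open("x", encoding="utf-8") as f:
        f.write("\n".join(lines))
    return path


if __name__ == "__main__":
    # Write into a throwaway directory so the real project is untouched.
    with tempfile.TemporaryDirectory() as tmp:
        rule = write_rule(
            tmp,
            slug="console-log",
            name="warn-console-log",
            event="file",
            pattern=r"console\.log\(",
            message="Found a console.log call.",  # hypothetical message text
        )
        print(rule.read_text(encoding="utf-8"))
```

The file name and the `name` field are separate values here because they can differ, as with `check-tests` in `hookify.require-tests.local.md`.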
