---
name: warn-console-log
enabled: true
event: file
pattern: console\.log\(
action: warn
---

🔍 **`console.log` detected**

You're adding a `console.log` statement. Please consider:
- Is this temporary debugging output, or should it be permanent logging?
- Will this ship to production?
- Should this use a logging library instead?
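
If the output needs to stay, one option is a level-gated logger that keeps debug messages out of production. Here is a minimal Node.js sketch: `createLogger`, `LEVELS`, the numeric ranks, and the `NODE_ENV` check are illustrative assumptions, not the API of any particular library.

```javascript
// Assumption: the level names and ranks are hypothetical; higher means more severe.
const LEVELS = { debug: 10, info: 20, warn: 30, error: 40 };

// Hypothetical helper: returns an object with one method per level.
// `write` receives each formatted line and defaults to stderr.
function createLogger(minLevel, write = (line) => process.stderr.write(line + "\n")) {
  const threshold = LEVELS[minLevel];
  const logger = {};
  for (const [name, rank] of Object.entries(LEVELS)) {
    logger[name] = (message) => {
      // Drop messages that are less severe than the configured minimum.
      if (rank >= threshold) write(`[${name}] ${message}`);
    };
  }
  return logger;
}

// Assumption: production builds set NODE_ENV to "production".
const log = createLogger(process.env.NODE_ENV === "production" ? "warn" : "debug");
log.debug("cache miss"); // suppressed when NODE_ENV is "production"
```

If the project already uses a logging library, prefer it over a hand-rolled helper like this one.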
