---
name: block-dangerous-rm
enabled: true
event: bash
pattern: rm\s+-rf
action: block
---

⚠️ **Dangerous rm command detected!**

`rm -rf` deletes recursively without prompting, so a wrong path could destroy important files. Before proceeding, please:
- Verify the path is correct
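- Consider a safer approach, such as `rm -ri` (which prompts before each deletion) or moving the files aside instead of deleting them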
- Make sure you have backups
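
One way to follow these steps is sketched here: check that the path exists, then move it into a holding directory so it stays recoverable. The `safe_remove` function, the `SAFE_TRASH_DIR` variable, and the `~/.safe-trash` location are hypothetical names chosen for illustration and are not part of hookify.

```bash
# Hypothetical helper (not part of hookify): move a path aside instead of deleting it.
safe_remove() {
  local target="${1:-}"
  # Assumption: SAFE_TRASH_DIR and ~/.safe-trash are illustrative names.
  local trash="${SAFE_TRASH_DIR:-$HOME/.safe-trash}"
  local slot

  # Verify the path: reject an empty argument or a path that does not exist.
  # The -L test lets a dangling symlink through, since -e is false for it.
  if [ -z "$target" ] || { [ ! -e "$target" ] && [ ! -L "$target" ]; }; then
    echo "safe_remove: no such path: $target" >&2
    return 1
  fi

  # Use a unique subdirectory so earlier items with the same name are not overwritten.
  mkdir -p -- "$trash" || return 1
  slot=$(mktemp -d "$trash/item.XXXXXX") || return 1

  # Move instead of delete, then print the new location for recovery.
  mv -- "$target" "$slot/" || return 1
  echo "$slot/$(basename -- "$target")"
}
```

For example, `safe_remove ./build` prints the path the directory was moved to. A moved copy is not a substitute for a real backup, and it still takes up disk space until you empty the holding directory.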
