---
name: require-tests-run
enabled: false
event: stop
action: block
conditions:
  - field: transcript
    operator: not_contains
    pattern: npm test|pytest|cargo test
---

**Tests not detected in transcript!**

Before stopping, please run the tests to verify that your changes work correctly.

Run one of the test commands this rule looks for:
- `npm test`
- `pytest`
- `cargo test`

**Note:** This rule blocks stopping if none of these test commands appears in the transcript.
It is disabled by default; set `enabled: true` only when you want strict test enforcement.
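
The intended check can be sketched as follows. This is a minimal illustration, not the plugin's actual rule engine. The names `TEST_COMMANDS` and `should_block_stop` are hypothetical.

```python
# Hypothetical names for illustration only; not part of the plugin's API.
TEST_COMMANDS = ("npm test", "pytest", "cargo test")


def should_block_stop(transcript: str) -> bool:
    """Return True when none of the test commands appears in the transcript."""
    return not any(command in transcript for command in TEST_COMMANDS)


print(should_block_stop("edited src/main.rs"))        # True
print(should_block_stop("$ cargo test --all"))        # False
print(should_block_stop("I will run pytest later."))  # False
```

In this sketch, any mention of a command lifts the block, so the check shows only that the text appeared, not that the tests ran or passed.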
