---
name: warn-sensitive-files
enabled: true
event: file
action: warn
conditions:
  - field: file_path
    operator: regex_match
    pattern: \.env$|\.env\.|credentials|secrets
---

🔐 **Sensitive file detected**

You're editing a file that may contain sensitive data:
- Ensure credentials are not hardcoded
- Use environment variables for secrets
- Verify this file is listed in `.gitignore`
- Consider using a secrets manager
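
A minimal sketch of which paths this rule's pattern flags and how to read a secret from the environment instead of hardcoding it. It assumes `regex_match` behaves like Python's `re.search` (a match anywhere in the path). The helpers `looks_sensitive` and `require_secret` and the variable `EXAMPLE_API_KEY` are hypothetical names, not part of the plugin.

```python
import os
import re

# Same pattern as this rule's file_path condition.
SENSITIVE_PATH = re.compile(r"\.env$|\.env\.|credentials|secrets")


def looks_sensitive(file_path: str) -> bool:
    """Hypothetical helper: True if the pattern occurs anywhere in the path."""
    # Assumption: regex_match searches the whole path, like re.search.
    return SENSITIVE_PATH.search(file_path) is not None


def require_secret(name: str) -> str:
    """Hypothetical helper: read a secret from an environment variable."""
    value = os.environ.get(name)
    if not value:
        # Fail when unset or empty rather than fall back to a hardcoded value.
        raise RuntimeError(f"environment variable {name} is not set")
    return value


# Usage (EXAMPLE_API_KEY is a hypothetical variable name):
# api_key = require_secret("EXAMPLE_API_KEY")
```

Under that assumption, `.env`, `.env.local`, and `config/secrets.yaml` are flagged, while `.envrc` is not. For the `.gitignore` check, `git check-ignore -v` followed by the file path reports the matching ignore rule, if there is one.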
