---
name: writing-hookify-rules
description: This skill should be used when the user asks to "create a hookify rule", "write a hook rule", "configure hookify", "add a hookify rule", or needs guidance on hookify rule syntax and patterns.
version: 0.1.0
---

# Writing Hookify Rules

## Overview

Hookify rules are markdown files with YAML frontmatter that define patterns to watch for and messages to show when those patterns match. Rules are stored in `.claude/hookify.{rule-name}.local.md` files.

## Rule File Format

### Basic Structure

```markdown
---
name: rule-identifier
enabled: true
event: bash|file|stop|prompt|all
pattern: regex-pattern-here
---

Message to show Claude when this rule triggers.
Can include markdown formatting, warnings, suggestions, etc.
```
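
To show how the two parts of a rule file relate, here is a minimal sketch that splits a simple-format rule into frontmatter and message. `parse_rule` is a hypothetical helper, not hookify's loader, and it assumes flat `key: value` lines only (no nested `conditions`).

```python
def parse_rule(text: str) -> tuple[dict[str, str], str]:
    """Hypothetical helper: split a flat rule into (frontmatter, message)."""
    lines = text.splitlines()
    if not lines or lines[0] != "---":
        raise ValueError("rule must start with '---'")
    # The next '---' line closes the frontmatter (ValueError if it is missing).
    end = lines.index("---", 1)
    frontmatter = {}
    for line in lines[1:end]:
        # Assumption: every frontmatter line is a flat "key: value" pair.
        key, _, value = line.partition(":")
        frontmatter[key.strip()] = value.strip()
    # Everything after the closing delimiter is the message body.
    return frontmatter, "\n".join(lines[end + 1:]).strip()


RULE = r"""---
name: warn-dangerous-rm
enabled: true
event: bash
pattern: rm\s+-rf
---

Dangerous command detected!
"""

fields, message = parse_rule(RULE)
print(fields["pattern"])  # rm\s+-rf
print(message)            # Dangerous command detected!
```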

### Frontmatter Fields

**name** (required): Unique identifier for the rule
- Use kebab-case: `warn-dangerous-rm`, `block-console-log`
- Be descriptive and action-oriented
- Start with a verb: warn, prevent, block, require, check

**enabled** (required): Boolean to activate/deactivate
- `true`: Rule is active
- `false`: Rule is disabled (won't trigger)
- Toggle this field to turn a rule off without deleting its file

**event** (required): Which hook event to trigger on
- `bash`: Bash tool commands
- `file`: Edit, Write, MultiEdit tools
- `stop`: When the agent is about to stop
- `prompt`: When the user submits a prompt
- `all`: All events
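
As a rough sketch of how `enabled` and `event` decide whether a rule is considered for a tool call, the mapping can be written out directly. `TOOL_EVENTS` and `applies` are hypothetical names, and only the tool-based events are covered.

```python
# Tool-to-event mapping taken from the event list; the constant name is hypothetical.
TOOL_EVENTS = {
    "Bash": "bash",
    "Edit": "file",
    "Write": "file",
    "MultiEdit": "file",
}


def applies(rule: dict, tool_name: str) -> bool:
    """Hypothetical helper: is this rule eligible for this tool call?"""
    if not rule["enabled"]:
        return False  # disabled rules never trigger
    # An "all" rule is eligible regardless of the tool.
    return rule["event"] == "all" or rule["event"] == TOOL_EVENTS.get(tool_name)


file_rule = {"enabled": True, "event": "file"}
print(applies(file_rule, "Write"))  # True
print(applies(file_rule, "Bash"))   # False
```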

**action** (optional): What to do when rule matches
- `warn`: Show message but allow operation (default)
- `block`: Prevent operation (PreToolUse) or stop session (Stop events)
- If omitted, defaults to `warn`

**pattern** (simple format): Regex pattern to match
- Use for single-condition rules
- Matches against `command` (bash events) or `new_text` (file events)
- Uses Python regex syntax

**Example:**
```yaml
event: bash
pattern: rm\s+-rf
```
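
A minimal sketch of how a simple-format rule could be evaluated, combining the implied field with the default action. `evaluate` and `SIMPLE_FIELDS` are hypothetical, and matching uses `re.search`, as in the pattern test under Testing Patterns.

```python
import re
from typing import Optional

# Field each event's simple `pattern` is checked against (hypothetical constant).
SIMPLE_FIELDS = {"bash": "command", "file": "new_text"}


def evaluate(rule: dict, tool_input: dict) -> Optional[str]:
    """Hypothetical helper: return the action to take, or None if no match."""
    value = tool_input.get(SIMPLE_FIELDS[rule["event"]], "")
    # The pattern may match anywhere in the value.
    if re.search(rule["pattern"], value):
        return rule.get("action", "warn")  # `warn` is the default action
    return None


rm_rule = {"event": "bash", "pattern": r"rm\s+-rf"}
print(evaluate(rm_rule, {"command": "rm -rf build"}))  # warn
print(evaluate(rm_rule, {"command": "ls -la"}))        # None
```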

### Advanced Format (Multiple Conditions)

For complex rules with multiple conditions:

```markdown
---
name: warn-env-file-edits
enabled: true
event: file
conditions:
  - field: file_path
    operator: regex_match
    pattern: \.env$
  - field: new_text
    operator: contains
    pattern: API_KEY
---

You're adding an API key to a .env file. Ensure this file is in .gitignore!
```

**Condition fields:**
- `field`: Which field to check
  - For bash: `command`
  - For file: `file_path`, `new_text`, `old_text`, `content`
  - For prompt: `user_prompt`
- `operator`: How to match
  - `regex_match`: Regex pattern matching
  - `contains`: Substring check
  - `equals`: Exact match
  - `not_contains`: Substring must NOT be present
  - `starts_with`: Prefix check
  - `ends_with`: Suffix check
- `pattern`: Pattern or string to match

**All conditions must match for the rule to trigger.**
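
The operators and the all-must-match rule can be sketched as follows, using the conditions from `warn-env-file-edits`. `OPERATORS` and `rule_matches` are hypothetical names.

```python
import re

# One predicate per operator: (field value, pattern) -> bool.
OPERATORS = {
    "regex_match": lambda value, pattern: re.search(pattern, value) is not None,
    "contains": lambda value, pattern: pattern in value,
    "equals": lambda value, pattern: value == pattern,
    "not_contains": lambda value, pattern: pattern not in value,
    "starts_with": lambda value, pattern: value.startswith(pattern),
    "ends_with": lambda value, pattern: value.endswith(pattern),
}


def rule_matches(conditions: list, tool_input: dict) -> bool:
    """Hypothetical helper: True only if every condition holds (logical AND)."""
    for condition in conditions:
        value = tool_input[condition["field"]]
        if not OPERATORS[condition["operator"]](value, condition["pattern"]):
            return False
    return True


env_conditions = [
    {"field": "file_path", "operator": "regex_match", "pattern": r"\.env$"},
    {"field": "new_text", "operator": "contains", "pattern": "API_KEY"},
]

print(rule_matches(env_conditions, {"file_path": ".env", "new_text": "API_KEY=x"}))   # True
print(rule_matches(env_conditions, {"file_path": ".env", "new_text": "DEBUG=1"}))     # False
```

Because conditions are combined with AND, alternatives belong in one `regex_match` pattern joined with `|`, or in separate rules.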

## Message Body

The markdown content after frontmatter is shown to Claude when the rule triggers.

**Good messages:**
- Explain what was detected
- Explain why it's problematic
- Suggest alternatives or best practices
- Use formatting for clarity (bold, lists, etc.)

**Example:**
```markdown
⚠️ **Console.log detected!**

You're adding console.log to production code.

**Why this matters:**
- Debug logs shouldn't ship to production
- Console.log can expose sensitive data
- Impacts browser performance

**Alternatives:**
- Use a proper logging library
- Remove before committing
- Use conditional debug builds
```

## Event Type Guide

### bash Events

Match Bash command patterns:

```markdown
---
name: warn-dangerous-commands
enabled: true
event: bash
pattern: sudo\s+|rm\s+-rf|chmod\s+777
---

Dangerous command detected!
```

**Common patterns:**
- Dangerous commands: `rm\s+-rf`, `dd\s+if=`, `mkfs`
- Privilege escalation: `sudo\s+`, `su\s+`
- Permission issues: `chmod\s+777`, `chown\s+root`
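
A quick sketch of what the combined bash pattern catches and misses. The sample commands and the `widened` variant are illustrative, and `re.search` semantics are assumed.

```python
import re

pattern = r"sudo\s+|rm\s+-rf|chmod\s+777"
# Hypothetical variant that also accepts the flags in the opposite order.
widened = r"sudo\s+|rm\s+-(rf|fr)|chmod\s+777"

commands = ["sudo apt update", "rm -rf build", "rm -fr build", "ls -la"]

caught = [cmd for cmd in commands if re.search(pattern, cmd)]
caught_widened = [cmd for cmd in commands if re.search(widened, cmd)]

print(caught)          # ['sudo apt update', 'rm -rf build']
print(caught_widened)  # ['sudo apt update', 'rm -rf build', 'rm -fr build']
```

Equivalent spellings such as `rm -fr` slip past a pattern unless it lists them.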

### file Events

Match Edit/Write/MultiEdit operations:

```markdown
---
name: warn-risky-code
enabled: true
event: file
pattern: console\.log\(|eval\(|innerHTML\s*=
---

Potentially problematic code pattern detected!
```

**Match on different fields:**
```markdown
---
name: warn-console-log-ts
enabled: true
event: file
conditions:
  - field: file_path
    operator: regex_match
    pattern: \.tsx?$
  - field: new_text
    operator: regex_match
    pattern: console\.log\(
---

Console.log in TypeScript file!
```

**Common patterns:**
- Debug code: `console\.log\(`, `debugger`, `print\(`
- Security risks: `eval\(`, `innerHTML\s*=`, `dangerouslySetInnerHTML`
- Sensitive files (match on `file_path` via `conditions`): `\.env$`, `credentials`, `\.pem$`
- Generated files (match on `file_path` via `conditions`): `node_modules/`, `dist/`, `build/`
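
A simple `pattern` is checked against `new_text`, so a path pattern has to target `file_path` instead. This sketch uses a made-up edit to show the difference, assuming `re.search` semantics.

```python
import re

# Hypothetical edit payload, keyed by the field names used in rules.
edit = {"file_path": "config/.env", "new_text": "API_KEY=placeholder"}

path_pattern = r"\.env$"

# Simple format: the pattern sees only the text being written.
simple_match = re.search(path_pattern, edit["new_text"]) is not None
# Condition with `field: file_path`: the pattern sees the path.
condition_match = re.search(path_pattern, edit["file_path"]) is not None

print(simple_match)     # False
print(condition_match)  # True
```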

### stop Events

Match when the agent is about to stop (completion checks):

```markdown
---
name: check-before-stop
enabled: true
event: stop
pattern: .*
---

Before stopping, verify:
- [ ] Tests were run
- [ ] Build succeeded
- [ ] Documentation updated
```

**Use for:**
- Reminders about required steps
- Completion checklists
- Process enforcement

### prompt Events

Match user prompt content (advanced):

```markdown
---
name: check-production-deploy
enabled: true
event: prompt
conditions:
  - field: user_prompt
    operator: contains
    pattern: deploy to production
---

Production deployment checklist:
- [ ] Tests passing?
- [ ] Reviewed by team?
- [ ] Monitoring ready?
```
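
Prompts vary in wording more than commands do, so an exact substring can miss. This sketch compares `contains` with a looser `regex_match`; the prompts and the regex are illustrative.

```python
import re

prompts = [
    "please deploy to production",
    "deploy to production now",
    "deploying to prod",
]

# `contains` is a substring check.
by_contains = [p for p in prompts if "deploy to production" in p]

# Hypothetical regex: \w* allows "deploying", "prod" allows the short form.
by_regex = [p for p in prompts if re.search(r"deploy\w*\s+to\s+prod", p)]

print(len(by_contains))  # 2
print(len(by_regex))     # 3
```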

## Pattern Writing Tips

### Regex Basics

**Literal characters:** Most characters match themselves
- `rm` matches "rm"
- `console` matches "console" (but `console.log` is not fully literal: the unescaped `.` also lets it match "consoleXlog")

**Special characters need escaping:**
- `.` (any char) → `\.` (literal dot)
- `(` `)` → `\(` `\)` (literal parens)
- `[` `]` → `\[` `\]` (literal brackets)

**Common metacharacters:**
- `\s` - whitespace (space, tab, newline)
- `\d` - digit (0-9)
- `\w` - word character (a-z, A-Z, 0-9, _)
- `.` - any character except newline
- `+` - one or more
- `*` - zero or more
- `?` - zero or one
- `|` - OR

**Examples:**
```
rm\s+-rf         Matches: rm -rf, rm  -rf
console\.log\(   Matches: console.log(
(eval|exec)\(    Matches: eval( or exec(
chmod\s+777      Matches: chmod 777, chmod  777
API_KEY\s*=      Matches: API_KEY=, API_KEY =
```
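
The example patterns can be checked directly with Python's `re` module. This sketch pairs each one with the strings it should match and adds an illustrative check of why the dot needs escaping; the variable names are arbitrary.

```python
import re

# Each pattern mapped to the strings it is expected to match.
examples = {
    r"rm\s+-rf": ["rm -rf", "rm  -rf"],
    r"console\.log\(": ["console.log("],
    r"(eval|exec)\(": ["eval(", "exec("],
    r"chmod\s+777": ["chmod 777", "chmod  777"],
    r"API_KEY\s*=": ["API_KEY=", "API_KEY ="],
}

all_match = all(
    re.search(pattern, text)
    for pattern, texts in examples.items()
    for text in texts
)
print(all_match)  # True

# An unescaped dot matches any character; an escaped dot matches only ".".
unescaped = re.search(r"console.log", "consoleXlog") is not None
escaped = re.search(r"console\.log", "consoleXlog") is not None
print(unescaped, escaped)  # True False
```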

### Testing Patterns

Test regex patterns before using them in a rule. This command prints a match object on success and `None` otherwise:

```bash
python3 -c "import re; print(re.search(r'your_pattern', 'test text'))"
```

Or use an online regex tester (such as regex101.com with the Python flavor selected).
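
A single test string only shows that a pattern can match. A small sketch like this one also checks inputs that should not match; `check_pattern` is a hypothetical helper and the sample commands are illustrative.

```python
import re


def check_pattern(pattern: str, should_match: list, should_not_match: list) -> list:
    """Hypothetical helper: return a description of every failing sample."""
    regex = re.compile(pattern)  # raises re.error if the pattern is invalid
    failures = [f"missed: {t}" for t in should_match if not regex.search(t)]
    failures += [f"false positive: {t}" for t in should_not_match if regex.search(t)]
    return failures


failures = check_pattern(
    r"chmod\s+777",
    should_match=["chmod 777 app.sh", "chmod -R 777 dist"],
    should_not_match=["chmod 755 app.sh"],
)
print(failures)  # ['missed: chmod -R 777 dist']
```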

### Common Pitfalls

**Too broad:**
```yaml
pattern: log    # Matches "log", "login", "dialog", "catalog"
```
Better: `console\.log\(|logger\.`

**Too specific:**
```yaml
pattern: rm -rf /tmp  # Misses other paths and extra whitespace
```
Better: `rm\s+-rf`
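
Both pitfalls are easy to see side by side. In this sketch, `hits` is a hypothetical helper and the sample inputs are made up.

```python
import re


def hits(pattern: str, samples: list) -> list:
    """Hypothetical helper: return the samples the pattern matches."""
    return [s for s in samples if re.search(pattern, s)]


code = ["console.log(x)", "logger.info(x)", "login()", "dialog.open()"]
print(len(hits(r"log", code)))                      # 4 (too broad)
print(len(hits(r"console\.log\(|logger\.", code)))  # 2

commands = ["rm -rf /tmp", "rm -rf /var", "rm  -rf /tmp"]
print(len(hits(r"rm -rf /tmp", commands)))  # 1 (too specific)
print(len(hits(r"rm\s+-rf", commands)))     # 3
```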

**Escaping issues:**
- YAML quoted strings: `"pattern"` requires double backslashes `\\s`
- YAML unquoted: `pattern: \s` works as-is
- **Recommendation**: Use unquoted patterns in YAML
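
To see the double-quote escaping without a YAML library, this sketch uses the standard `json` module as a stand-in, since JSON strings treat `\\` and an unknown escape like `\s` the same way YAML double-quoted scalars do. It is not hookify's parser.

```python
import json

# Stand-in: JSON string parsing mimics a YAML double-quoted scalar here.
doubled = json.loads(r'"rm\\s+-rf"')  # the doubled backslash collapses to one
print(doubled)  # rm\s+-rf

try:
    json.loads(r'"rm\s+-rf"')  # \s is not a valid escape inside double quotes
    single_ok = True
except json.JSONDecodeError:
    single_ok = False
print(single_ok)  # False
```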

## File Organization

- **Location:** All rules in `.claude/` directory
- **Naming:** `.claude/hookify.{descriptive-name}.local.md`
- **Gitignore:** Add `.claude/*.local.md` to `.gitignore`

**Good names:**
- `hookify.dangerous-rm.local.md`
- `hookify.console-log.local.md`
- `hookify.require-tests.local.md`
- `hookify.sensitive-files.local.md`

**Bad names:**
- `hookify.rule1.local.md` (not descriptive)
- `hookify.md` (missing the rule name and `.local`)
- `danger.local.md` (missing the `hookify.` prefix)
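
The structural part of the naming convention can be sketched as a regex. `is_rule_filename` is hypothetical, and requiring a kebab-case name segment is an assumption carried over from the `name` field guidance.

```python
import re

# Assumption: the name segment is lowercase kebab-case.
RULE_FILENAME = re.compile(r"hookify\.[a-z0-9]+(-[a-z0-9]+)*\.local\.md")


def is_rule_filename(filename: str) -> bool:
    """Hypothetical helper: does the whole filename fit the convention?"""
    return RULE_FILENAME.fullmatch(filename) is not None


print(is_rule_filename("hookify.dangerous-rm.local.md"))  # True
print(is_rule_filename("hookify.md"))                     # False
print(is_rule_filename("danger.local.md"))                # False
```

`hookify.rule1.local.md` passes this check: whether a name is descriptive is a judgment a regex cannot make.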

## Workflow

### Creating a Rule

1. Identify the unwanted behavior
2. Determine which tool is involved (Bash, Edit, etc.)
3. Choose the event type (bash, file, stop, etc.)
4. Write the regex pattern
5. Create `.claude/hookify.{name}.local.md` under the project root
6. Test immediately - rules are read dynamically on the next tool use
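
Steps 4 and 5 can be sketched as a small script that validates the pattern and writes a simple-format rule. `write_rule` is a hypothetical helper, it assumes the pattern is safe to leave unquoted in YAML, and the usage writes to a temporary directory instead of a real project.

```python
import re
import tempfile
from pathlib import Path


def write_rule(root: Path, name: str, event: str, pattern: str, message: str) -> Path:
    """Hypothetical helper: create .claude/hookify.{name}.local.md under root."""
    re.compile(pattern)  # fail early on an invalid regex
    rules_dir = root / ".claude"
    rules_dir.mkdir(exist_ok=True)
    path = rules_dir / f"hookify.{name}.local.md"
    # Assumption: the pattern needs no YAML quoting.
    path.write_text(
        f"---\nname: {name}\nenabled: true\nevent: {event}\n"
        f"pattern: {pattern}\n---\n\n{message}\n",
        encoding="utf-8",
    )
    return path


with tempfile.TemporaryDirectory() as tmp:
    rule_path = write_rule(
        Path(tmp), "warn-dangerous-rm", "bash", r"rm\s+-rf", "Dangerous command detected!"
    )
    written = rule_path.read_text(encoding="utf-8")

print(rule_path.name)  # hookify.warn-dangerous-rm.local.md
```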

### Refining a Rule

1. Edit the `.local.md` file
2. Adjust the pattern or message
3. Test immediately - changes take effect on the next tool use

### Disabling a Rule

- **Temporary:** Set `enabled: false` in frontmatter
- **Permanent:** Delete the `.local.md` file
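
Temporary disabling is a one-line change, sketched here on the rule's text. `set_enabled` is a hypothetical helper that assumes the first line starting with `enabled:` is the frontmatter field.

```python
import re


def set_enabled(rule_text: str, enabled: bool) -> str:
    """Hypothetical helper: rewrite the `enabled` field, leaving the rest intact."""
    value = "true" if enabled else "false"
    # Assumption: the first "enabled:" line belongs to the frontmatter.
    return re.sub(
        r"^enabled:.*$", f"enabled: {value}", rule_text, count=1, flags=re.MULTILINE
    )


rule = "---\nname: my-rule\nenabled: true\nevent: bash\npattern: mkfs\n---\n\nWarning\n"
disabled = set_enabled(rule, False)
print("enabled: false" in disabled)  # True
```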

## Examples

See `${CLAUDE_PLUGIN_ROOT}/examples/` for complete examples:
- `dangerous-rm.local.md` - Block dangerous rm commands
- `console-log-warning.local.md` - Warn about console.log
- `sensitive-files-warning.local.md` - Warn about editing .env files

## Quick Reference

**Minimum viable rule:**
```markdown
---
name: my-rule
enabled: true
event: bash
pattern: dangerous_command
---

Warning message here
```

**Rule with conditions:**
```markdown
---
name: my-rule
enabled: true
event: file
conditions:
  - field: file_path
    operator: regex_match
    pattern: \.ts$
  - field: new_text
    operator: contains
    pattern: any
---

Warning message
```

**Event types:**
- `bash` - Bash commands
- `file` - File edits
- `stop` - Completion checks
- `prompt` - User input
- `all` - All events

**Field options:**
- Bash: `command`
- File: `file_path`, `new_text`, `old_text`, `content`
- Prompt: `user_prompt`

**Operators:**
- `regex_match`, `contains`, `equals`, `not_contains`, `starts_with`, `ends_with`
